# Running Claude Managed Agents sandboxes on Kubernetes

This is the recipe for running the self-hosted sandboxes of Claude Managed
Agents (CMA) on a Kubernetes cluster, one gVisor pod per session, managed by
the [Agent Sandbox](https://github.com/kubernetes-sigs/agent-sandbox)
controller. [`../README.md`](../README.md) says what the dispatcher and the
sandbox pod each do; this file explains how to install and run them.

The recipe installs with the Helm chart in `chart/`, named `cma-sandboxes`,
which each `sandboxes-v<version>` release publishes to
`oci://us-docker.pkg.dev/anthropic-public-registry/sandboxes/charts/cma-sandboxes`. One
release holds the sandboxes of one environment, in a namespace of its own.

## Layout

- `chart/` — the Helm chart `cma-sandboxes`: `values.yaml` documents every
  setting, `values.schema.json` refuses a misspelled one, and `examples/` has
  a complete settings file for each kind of cluster.
- `chart_test.go` — renders the chart with `helm` for each kind of cluster and
  checks what an install depends on.
- `install-agent-sandbox.sh` — installs the Agent Sandbox controller on a
  cluster other than GKE ([Install the controller](#install-the-controller)).

## Prerequisites

You need a cluster whose nodes can run gVisor, the Agent Sandbox controller,
a CNI that enforces NetworkPolicy, and `kubectl` 1.27 or newer and `helm` 3
or newer on the machine you install from. The settings this list names go in
the chart's settings file ([Install](#install), step 3).

**GKE.** Enable the Agent Sandbox add-on
(`gcloud beta container clusters update CLUSTER --enable-agent-sandbox`) and
add a GKE Sandbox node pool (`--sandbox type=gvisor`); on Autopilot the pool
is provisioned for you. The add-on serves `v1alpha1`, `v1beta1` or both,
depending on the GKE version, and the chart asks the cluster which it serves
([Upgrading a GKE cluster](#upgrading-a-gke-cluster)).
The cluster must enforce NetworkPolicy: Dataplane V2 (Autopilot has it) or
Calico on a Standard cluster. On a cluster that uses Cloud DNS for GKE, which
is the Autopilot default, set `gke.dns: cloudDns`. On a Standard cluster on
kube-dns that runs NodeLocal DNSCache, which new clusters do by default from
1.34.1-gke.3720000, set `gke.dns: nodeLocalCache`
([Network egress](#network-egress)). The optional hostname egress
mode needs Dataplane V2.
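
A minimal sketch of checking the NetworkPolicy requirement before you install.
The function name is made up, and it assumes that `gcloud` already has the
cluster's region or zone as its default and that the cluster reports the two
fields and values below:

```sh
# Hypothetical helper: succeeds when CLUSTER has Dataplane V2 or Calico.
gke_enforces_network_policy() {
  # Assumption: Dataplane V2 clusters report ADVANCED_DATAPATH here.
  datapath=$(gcloud container clusters describe "$1" --format 'value(networkConfig.datapathProvider)') || return 2
  [ "$datapath" = ADVANCED_DATAPATH ] && return 0
  # Assumption: a Standard cluster with Calico reports True here.
  calico=$(gcloud container clusters describe "$1" --format 'value(networkPolicy.enabled)') || return 2
  [ "$calico" = True ]
}
```

Run it as `gke_enforces_network_policy CLUSTER && echo enforced`. It reads
configuration only and sends no test traffic.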

**EKS.** Install the upstream Agent Sandbox controller with its extensions
([Install the controller](#install-the-controller)). Create a node group for
sandboxes with gVisor's `runsc` installed and registered as a containerd
handler named `runsc`, labelled and tainted
`cma.anthropic.com/sandbox-node=true`; with `platform: eks` the chart
registers the `gvisor` RuntimeClass against that group. Use a CNI that
enforces NetworkPolicy (the VPC CNI with network policy enabled, or Cilium).
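
A node with the label but no taint accepts other workloads. This sketch, under
a made-up function name, lists such nodes. It compares the taint's key only,
not its value or effect:

```sh
# Hypothetical helper: prints each labelled sandbox node that lacks the taint.
untainted_sandbox_nodes() {
  key=cma.anthropic.com/sandbox-node
  # One line per node: its name, then the keys of its taints.
  kubectl get nodes -l "$key=true" \
    -o jsonpath='{range .items[*]}{.metadata.name} {.spec.taints[*].key}{"\n"}{end}' |
    awk -v key="$key" '{ for (i = 2; i <= NF; i++) if ($i == key) next; print $1 }'
}
```

It also prints nothing when no node carries the label, so confirm that
`kubectl get nodes -l cma.anthropic.com/sandbox-node=true` lists the group.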

**Anything else.** The upstream controller as above, a RuntimeClass for
gVisor or another sandboxed runtime, whose name goes in `runtimeClass.name`,
and a NetworkPolicy-enforcing CNI.
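
A minimal sketch of such a RuntimeClass, assuming the container runtime on
your sandbox nodes registers gVisor under the handler name `runsc`. The file
name and the `example.com/sandbox-node` label and taint are placeholders for
your own:

```sh
# Write the manifest; nothing reaches the cluster until you apply it.
cat > runtimeclass.yaml <<'EOF'
apiVersion: node.k8s.io/v1
kind: RuntimeClass
metadata:
  name: gvisor              # the value of runtimeClass.name
handler: runsc              # assumption: the handler name on your nodes
scheduling:
  nodeSelector:
    example.com/sandbox-node: "true"   # hypothetical node label
  tolerations:
    - key: example.com/sandbox-node    # hypothetical node taint
      operator: Exists
      effect: NoSchedule
EOF
```

Apply it with `kubectl apply -f runtimeclass.yaml`. The `scheduling` block
keeps pods of this class on nodes that have the handler.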

**Which controller version.** The chart works with upstream release v1.0.1
and with the add-on of GKE 1.35, 1.36 and 1.37. On a cluster other than GKE,
[install-agent-sandbox.sh](#install-the-controller) installs that release with
its image pinned by digest. The controller creates every sandbox pod in the
cluster, in every namespace, so treat a new version as a change to the sandbox
boundary. Before you move to one:

1. Compare its ClusterRoles and bindings with those of the version you run.
2. Read its release notes for changes to `SandboxTemplate`, `SandboxClaim`,
   `Sandbox` and the network policy the controller manages. The chart turns
   that policy off and ships its own, so a release that stops honouring
   `networkPolicyManagement: Unmanaged` changes what a sandbox can reach.
3. Upgrade a cluster that serves no sessions first, run `preflight` there
   ([Install](#install), step 4), and run one session.

Google upgrades the GKE add-on with the cluster, so step 3 is the only check
you control there: run `preflight` after every cluster upgrade. It reads the
template as the cluster stores it and creates a sandbox in a dry run, so a
changed schema or admission policy fails a check.
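
Step 1 can be sketched as a diff of two release manifests. The function and
file names are made up, and it assumes each manifest separates its objects
with `---` and writes the top-level `kind:` unquoted and unindented:

```sh
# Hypothetical helper: prints only the ClusterRole and ClusterRoleBinding
# documents of a multi-document manifest.
rbac_docs() {
  awk '
    function emit() { if (keep) printf "---\n%s", doc; doc = ""; keep = 0 }
    /^---/ { emit(); next }                              # end of a document
    /^kind: ClusterRole(Binding)?[ \t]*$/ { keep = 1 }   # top-level kind only
    { doc = doc $0 "\n" }
    END { emit() }
  ' "$1"
}
```

Run `rbac_docs current.yaml > a.yaml`, `rbac_docs newer.yaml > b.yaml` and
`diff -u a.yaml b.yaml`, then read every added verb and resource.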

### Install the controller

On every cluster but GKE, which has the add-on, run the script once, as a
cluster administrator, before you install the chart. Run it from a checkout of
this repository at the tag of the sandboxes release you install,
`sandboxes-v<version>`:

```sh
sh sandboxes/kubernetes/install-agent-sandbox.sh --context CONTEXT
```

It downloads the Agent Sandbox release's manifest, refuses it if its SHA-256
is not the recorded one, applies it with the controller's image pinned by
digest, and waits up to three minutes for the controller to start. It needs
`kubectl`, `curl`, `awk`, `mktemp`, `tr` and `sha256sum` or `shasum`.
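
The checksum step amounts to something like the sketch below. It is an
illustration under a made-up name, not the script's own code, and the expected
hash is whatever value you trust for the file:

```sh
# Hypothetical helper: succeeds when FILE ($1) has the SHA-256 given as $2.
verify_sha256() {
  if command -v sha256sum >/dev/null 2>&1; then
    actual=$(sha256sum "$1")
  else
    actual=$(shasum -a 256 "$1")   # fallback where sha256sum is missing
  fi
  # Both tools print "HASH  FILE"; keep the text before the first space.
  [ "${actual%% *}" = "$2" ]
}
```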

If the cluster already has a controller or its CustomResourceDefinitions, the
script changes nothing and prints what it found, unless the controller's image
names the recorded digest. An image named by tag alone does not count.

Add `--replace` to put this script's version in place of a controller that you
installed with the script or with `kubectl apply`, or to finish a first run that
stopped part way. It installs without checking what is there, even over a newer
release or beside a controller in another namespace, so check first with
`kubectl --context CONTEXT get deployments --all-namespaces`. Then download the
manifest from the address that `--help` prints and save a copy as
`dry-run.yaml`. In the copy, replace the controller's image with the one
`--help` prints, which carries the digest, or with your `--image` copy followed
by `@` and that digest. Then ask the cluster what it would refuse, with a dry
run that changes nothing:

```sh
kubectl --context CONTEXT apply --server-side --dry-run=server -f dry-run.yaml
```

If the cluster refuses an object, do not use `--replace`: it would stop part
way. A line that begins `Warning: failed to migrate` is not a refusal. After a
first run that stopped part way, an error that the namespace was not found is
expected. Also check that the manifest still serves every API version that
other applications use. If Helm or another tool manages the controller, change
it with that tool alone.
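
One way to make `dry-run.yaml`, as a sketch under a made-up name. It assumes
the manifest writes the image unquoted on an `image:` line; `OLD` is the image
the manifest names and `NEW` is the digest-pinned one:

```sh
# Hypothetical helper: prints MANIFEST ($1) with image OLD ($2) replaced by
# NEW ($3), and fails when no line named OLD.
pin_image() {
  awk -v old="$2" -v new="$3" '
    $NF == old && $(NF - 1) == "image:" { sub(/image:.*/, "image: " new); n++ }
    { print }
    END { if (!n) exit 1 }
  ' "$1"
}
```

Run it as `pin_image sandbox-with-extensions.yaml OLD NEW > dry-run.yaml`. The
failure on no match keeps a mistyped `OLD` from passing unnoticed.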

Where GitHub or `registry.k8s.io` is out of reach, download the manifest
elsewhere, copy the image to your registry, and name both copies. `IMAGE` is
the image as `--help` prints it, and `COPY` is its name in your registry. A
copy with another digest leaves the controller in `ImagePullBackOff`. Pass the
same `--image` on every later run, or the controller moves back to
`registry.k8s.io`:

```sh
docker buildx imagetools create --tag COPY IMAGE
sh sandboxes/kubernetes/install-agent-sandbox.sh --context CONTEXT --manifest sandbox-with-extensions.yaml --image COPY
```
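
To catch a copy with another digest before the controller tries to pull it,
compare the two. This sketch has a made-up name and assumes that `IMAGE` ends
in `@` and its digest, and that the first `Digest:` line `imagetools inspect`
prints is the copy's own:

```sh
# Hypothetical helper: succeeds when COPY ($1) has the digest IMAGE ($2) names.
copy_matches() {
  want=${2##*@}   # the text after the last @, such as sha256:...
  # Assumption: the first "Digest:" line is the top-level manifest's.
  got=$(docker buildx imagetools inspect "$1" | awk '$1 == "Digest:" && !seen++ { print $2 }')
  [ -n "$got" ] && [ "$got" = "$want" ]
}
```

Run `copy_matches COPY IMAGE` between the two commands above.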

## Install

The chart takes its own version, which is the release's, as the tag of both
images, and pulls them from
`us-docker.pkg.dev/anthropic-public-registry/sandboxes`
([Images](../README.md#images)). To run images you built yourself, build them
from a checkout of this repository at the release's tag,
`sandboxes-v<version>`, push them under that version and name the registry in
`image.registry`:

```sh
TAG=<version>   # the release's version, which is the chart's
docker buildx build -f sandboxes/dispatcher/Dockerfile -t "REGISTRY/cma-dispatcher:$TAG" --push sandboxes
docker buildx build -t "REGISTRY/cma-sandbox:$TAG" --push sandboxes/image
```

1. Create the environment
   (`ant beta:environments create --config 'type: self_hosted'`) and an
   environment key for it, which the Console issues. Create the namespace and
   give it the two labels that hold every pod in it to the restricted Pod
   Security Standard; the chart does not create the namespace. Then load the
   key, the environment's id and the base URL into one Secret; the dispatcher
   is the only pod that mounts it:

   ```sh
   kubectl create namespace cma
   kubectl label namespace cma pod-security.kubernetes.io/enforce=restricted pod-security.kubernetes.io/enforce-version=latest
   kubectl -n cma create secret generic cma-environment \
     --from-literal=ANTHROPIC_ENVIRONMENT_KEY="$KEY" \
     --from-literal=ANTHROPIC_ENVIRONMENT_ID="$ENV_ID" \
     --from-literal=ANTHROPIC_BASE_URL="https://api.anthropic.com"   # or your custom base URL
   ```

   The chart takes only that Secret's name (`environment.secretName`), so the
   key can live in your own vault, under its audit and rotation. Have the
   External Secrets Operator, or a tool like it, write a Secret of that name
   with those three keys into the namespace, in place of the last command. The
   dispatcher reads the key when it starts, so restart it after the key
   changes ([Rotating the environment key](#rotating-the-environment-key)).

   Whoever holds the key can read every session in its environment and post
   tool results to it. Grant these rights in this namespace to as few people and
   service accounts as you can, because each can give its holder the key:
   reading or changing Secrets (the same Secret holds `ANTHROPIC_BASE_URL`,
   which decides where the dispatcher sends the key), creating pods or any
   object that makes them, changing a running pod, and running a command in
   the dispatcher's pod or adding a debug container to it.

2. Make the dispatcher's TLS certificate. One self-signed certificate is its
   own CA: the dispatcher serves it and the sandboxes trust it. Its name must
   be the dispatcher's Service address inside the namespace:

   ```sh
   openssl req -x509 -newkey ec -pkeyopt ec_paramgen_curve:P-256 -nodes -days 825 \
     -subj "/CN=cma-dispatcher.cma.svc" \
     -addext "subjectAltName=DNS:cma-dispatcher.cma.svc" \
     -keyout tls.key -out tls.crt
   kubectl -n cma create secret tls cma-dispatcher-tls --cert=tls.crt --key=tls.key \
     --dry-run=client -o yaml | kubectl apply -f -
   kubectl -n cma create configmap cma-dispatcher-ca --from-file=ca.crt=tls.crt \
     --dry-run=client -o yaml | kubectl apply -f -
   ```

   Renew before day 825 by running the same commands again and restarting
   the dispatcher; running sandboxes keep the old CA until they are replaced.

3. Write the settings file. Your choices go in one YAML file,
   `cma-values.yaml` in the commands below. This one is for a GKE cluster
   against `api.anthropic.com`:

   ```yaml
   platform: gke
   egress:
     clusterCIDRs:
       - 203.0.113.10/32        # the cluster's API endpoint
     cmaServer:
       public: true
   ```

   Three settings must come from you:

   | Setting | What to put there |
   |---|---|
   | `platform` | The kind of cluster: `gke` for GKE with the Agent Sandbox add-on, `eks`, or `generic` for any other cluster with the upstream controller. |
   | `egress.cmaServer` | Where the CMA server is, as exactly one of `public: true` (`api.anthropic.com`, or a custom base URL on a public address), `pods` (the `namespace` and `matchLabels` of a server in this cluster) and `cidr` (a server on a private address outside the cluster, such as `10.20.0.5/32`). With `pods` or `cidr`, `port` is the server's port. |
   | `egress.clusterCIDRs`, or `egress.clusterIsPrivate: true` | The cluster's API endpoint, and any range of yours outside the private ranges, so that sandboxes are kept off them. [Network egress](#network-egress) says how to find them and when `egress.clusterIsPrivate: true` takes their place. |

   Six more groups of settings depend on the cluster and on how you admit images:

   | Setting | What to put there |
   |---|---|
   | `image.dispatcherDigest`, `image.sandboxDigest` | The two digests the release's notes list ([Images](../README.md#images)). The cluster then pulls exactly those images. Left out, it pulls them by the release's version tag. |
   | `image.registry`, `image.tag` | Only when the cluster pulls from a mirror or runs images you built: the registry you pushed both images to, and their tag when it is not the release's version. |
   | `gke.dns`, `gke.kubeDnsUpstreamIP` | On GKE, how the cluster serves DNS: `kubeDns` unless you change it. [Network egress](#network-egress) says when to change it. |
   | `gke.sandboxAPIVersion` | On GKE, the Agent Sandbox API version: `auto` unless you name `v1alpha1` or `v1beta1` ([Upgrading a GKE cluster](#upgrading-a-gke-cluster)). |
   | `runtimeClass.name`, `runtimeClass.create` | The RuntimeClass sandbox pods run under, `gvisor` unless you change it. `kubectl get runtimeclass` lists the cluster's. On `eks` the chart creates it for the `runsc` node group unless `runtimeClass.create` is `false`. |
   | `sandbox.workspace.storageClassName` | The StorageClass of each session's `/workspace` volume. Left out, it is the cluster's default class, the one `kubectl get storageclass` marks `(default)`. |

   Every other setting has a default, among them the sandbox's resources,
   idle timeout and volume size, the warm pool's size, the retention period,
   and the names of the two Secrets and the ConfigMap made above
   (`environment.secretName`, `tls.secretName`, `tls.caConfigMap`).
   `chart/values.yaml` documents each one, and `chart/examples/` has a
   complete file for each kind of cluster.

4. Install and check. `--wait` holds the command until the dispatcher is
   ready. `preflight` then runs from your own machine with your kubeconfig,
   not inside the pod, because it reads kinds (templates, RuntimeClasses,
   StorageClasses, the namespace, the Deployment) that the dispatcher's Role
   does not grant. It needs the same three variables the Secret holds, with
   `$BASE_URL` set to a base URL your machine can reach, and
   `-skip-network-probe` until the network probe exists
   (`../dispatcher/README.md` says how to build the binary and lists the
   checks). On GKE it also fails when the add-on's schema is too old to store
   `networkPolicyManagement`:

   ```sh
   helm install cma oci://us-docker.pkg.dev/anthropic-public-registry/sandboxes/charts/cma-sandboxes --version <version> --namespace cma -f cma-values.yaml --wait
   ANTHROPIC_ENVIRONMENT_KEY="$KEY" ANTHROPIC_ENVIRONMENT_ID="$ENV_ID" ANTHROPIC_BASE_URL="$BASE_URL" \
     cma-dispatcher preflight -namespace cma -skip-network-probe -claim-mode direct -api-version auto   # GKE
   ANTHROPIC_ENVIRONMENT_KEY="$KEY" ANTHROPIC_ENVIRONMENT_ID="$ENV_ID" ANTHROPIC_BASE_URL="$BASE_URL" \
     cma-dispatcher preflight -namespace cma -skip-network-probe   # eks, generic
   kubectl -n cma get sandboxwarmpool cma-sandbox        # READY should reach 2 (stays 0 on GKE)
   ```

   Nothing repeats these checks while the dispatcher runs. Run `preflight`
   again after any change to the cluster, its network plugin, the controller
   or the chart's settings.
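
The rights step 1 warns about can be spot-checked per account with
`kubectl auth can-i`. This is a sketch: the function name is made up, the list
of verbs and resources is an assumed and partial reading of step 1, and you
need the right to impersonate the account you check:

```sh
# Hypothetical helper: prints which key-exposing rights ACCOUNT ($1) holds in
# NAMESPACE ($2). Assumption: the list below is partial; extend it as needed.
key_rights() {
  while read -r verb resource sub; do
    # ${sub:+...} adds --subresource only on lines with a third column.
    if kubectl auth can-i "$verb" "$resource" ${sub:+"--subresource=$sub"} \
        --namespace "$2" --as "$1" --quiet </dev/null; then
      echo "$verb $resource${sub:+/$sub}"
    fi
  done <<'EOF'
get secrets
list secrets
watch secrets
patch secrets
update secrets
create pods
create deployments.apps
create jobs.batch
create sandboxes.agents.x-k8s.io
patch pods
update pods
create pods exec
patch pods ephemeralcontainers
update pods ephemeralcontainers
EOF
}
```

For example, `key_rights system:serviceaccount:cma:default cma` should print
nothing. A failed request also prints no line for that right, so read any
errors.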

Defaults worth knowing: on the upstream controller the warm pool keeps 2
pods ready (`sandbox.warmPoolSize`). On the GKE add-on the pool is empty and
each session's sandbox is created when its first work item arrives, which
took about eight seconds from creation to a running pod on a GKE Sandbox node
with the image already pulled. Each sandbox gets a 10 GiB `ReadWriteOnce`
volume at `/workspace` (`sandbox.workspace.size`), 2 GiB of scratch space at
`/tmp`, and 2 GiB at `/mnt/memory` for the session's memory stores. It
requests 0.5 CPU and 1 GiB of memory and is limited to 2 CPU and 4 GiB
(`sandbox.resources`), and the worker stops 30 minutes after a session goes
idle (`sandbox.idleTimeout`).

On the GKE add-on, whose `v1alpha1` template schema stores no
`volumeClaimTemplates`, the dispatcher puts the claim on each sandbox itself,
from the same two `sandbox.workspace` settings, `size` and `storageClassName`.
Either way the volume survives the idle suspend and is deleted with the
sandbox. A suspended sandbox therefore holds its disk until the session ends
or the dispatcher deletes it after `dispatcher.retentionDays` idle days; the
default of 0 turns that deletion off.
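
A sketch of changing three of those defaults in a second settings file. The
file name and the numbers are examples, and the value formats are assumptions
to check against `chart/values.yaml`:

```sh
# Hypothetical overlay file; example values only.
cat > cma-sizing.yaml <<'EOF'
sandbox:
  warmPoolSize: 4        # must stay 0 on gke, which keeps no warm pool
  workspace:
    size: 20Gi           # assumption: a Kubernetes quantity
dispatcher:
  retentionDays: 7       # delete a sandbox and its volume after 7 idle days
EOF
```

Pass `-f cma-values.yaml -f cma-sizing.yaml` on the install and on every
upgrade. Where both files set a key, Helm takes the later file's value.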

## What the chart refuses

Helm checks the settings file before it sends anything to the cluster, and
stops with a message that names the setting to fix. It refuses:

- a setting it does not know, so a misspelled name is an error and not a line
  Helm ignores;
- an empty `egress.clusterCIDRs` unless `egress.clusterIsPrivate` is `true`,
  so the API endpoint is never left reachable by omission;
- a missing `platform`, an empty `image.registry`, or one image's digest
  without the other's;
- an `egress.cmaServer` that names no location or more than one;
- a GKE-only setting (`gke.dns: cloudDns` or `nodeLocalCache`, a named
  `gke.sandboxAPIVersion`, `egress.mode: fqdnGke`) on another platform;
- `gke.dns: nodeLocalCache` without `gke.kubeDnsUpstreamIP`;
- a `sandbox.warmPoolSize` above 0 on `gke`, which keeps no warm pool.

To run the same checks and read the objects without touching the cluster, use
`helm template cma oci://us-docker.pkg.dev/anthropic-public-registry/sandboxes/charts/cma-sandboxes --version <version> --namespace cma -f cma-values.yaml`.
On `gke` that command writes the template and the warm pool at `v1alpha1`. For a
cluster that serves `v1beta1`, add
`--api-versions extensions.agents.x-k8s.io/v1beta1`.
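
A small wrapper can show which Agent Sandbox API versions a render uses. It is
a sketch under a made-up name, and it assumes the rendered `apiVersion` values
are unquoted:

```sh
CHART=oci://us-docker.pkg.dev/anthropic-public-registry/sandboxes/charts/cma-sandboxes

# Hypothetical helper: renders chart version $1, passes any further arguments
# to helm, and fails when the chart refuses the settings file.
rendered_sandbox_apis() {
  version=$1; shift
  rendered=$(helm template cma "$CHART" --version "$version" --namespace cma -f cma-values.yaml "$@") || return 1
  printf '%s\n' "$rendered" |
    awk '$1 == "apiVersion:" && $2 ~ /agents\.x-k8s\.io\// { print $2 }' | sort -u
}
```

Compare `rendered_sandbox_apis VERSION` with
`rendered_sandbox_apis VERSION --api-versions extensions.agents.x-k8s.io/v1beta1`.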

## Network egress

With the default, `egress.mode: publicInternet`, the policies let a sandbox
reach the public IPv4 internet and cluster DNS and nothing else. The
`cma-sandbox-internet` policy allows everything outbound except the private
ranges (10/8, 172.16/12, 192.168/16, 100.64/10, and the link-local range that
holds the cloud metadata server); the `cma-sandbox-baseline` policy allows
DNS and, inbound, only the dispatcher. On `gke` the chart also denies
`gke.serviceCIDR`, by default 34.118.224.0/20, the Service range new GKE
clusters get, which is public address space. The chart's policies are the
whole egress allowance, since the template turns the controller's own managed
policy off.
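
To see whether an address of yours is already covered, the ranges above can be
restated as a test. This is a sketch under a made-up name, assuming the IPv4
link-local range 169.254/16 and the default `gke.serviceCIDR`; the rendered
policy is the authority:

```sh
# Hypothetical helper: succeeds when IPv4 address $1 is in a blocked range.
# Pass "gke" as $2 to include the default gke.serviceCIDR.
in_blocked_range() {
  IFS=. read -r a b c _ <<EOF
$1
EOF
  [ "$a" -eq 10 ] && return 0                                          # 10/8
  [ "$a" -eq 172 ] && [ "$b" -ge 16 ] && [ "$b" -le 31 ] && return 0   # 172.16/12
  [ "$a" -eq 192 ] && [ "$b" -eq 168 ] && return 0                     # 192.168/16
  [ "$a" -eq 100 ] && [ "$b" -ge 64 ] && [ "$b" -le 127 ] && return 0  # 100.64/10
  [ "$a" -eq 169 ] && [ "$b" -eq 254 ] && return 0                     # link-local
  # 34.118.224.0/20 covers third octets 224 to 239.
  [ "${2:-}" = gke ] && [ "$a" -eq 34 ] && [ "$b" -eq 118 ] &&
    [ "$c" -ge 224 ] && [ "$c" -le 239 ] && return 0
  return 1
}
```

For a whole range, test its first and last address.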

You must add two kinds of entry to the internet policy's `except` list before
the first session runs, and `egress.clusterCIDRs` is where they go: the
cluster's API endpoint as a `/32`, and any pod, service or node range of
yours that falls outside the blocked ranges.
`gcloud container clusters describe CLUSTER --format 'value(endpoint)'`
prints a GKE endpoint's address.
`aws eks describe-cluster --name CLUSTER --query cluster.endpoint` prints an
EKS endpoint's URL, and each address its host name resolves to goes in the
list. Set `egress.clusterIsPrivate: true` instead only when all of them
already sit inside the blocked ranges. Sandbox nodes must not carry public
addresses (use a private cluster or a private node pool), or their range goes
in that list too. The worker container checks at start that it cannot connect
to the cloud metadata address or the cluster's API Service address, and
refuses to run when it can; the check covers only those addresses, not the
control plane's own endpoint or any other range of yours.
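
On EKS the lookup can be sketched as below. The function name is made up, it
assumes `dig` is installed, and it covers the API endpoint only, not your pod,
service or node ranges:

```sh
# Hypothetical helper: prints a clusterCIDRs block for EKS cluster $1.
eks_cluster_cidrs() {
  url=$(aws eks describe-cluster --name "$1" --query cluster.endpoint --output text) || return 1
  host=${url#https://}
  printf 'egress:\n  clusterCIDRs:\n'
  # dig can print alias names too, so keep IPv4 addresses only.
  dig +short A "$host" | grep -E '^[0-9]+(\.[0-9]+){3}$' | sort -u | sed 's|.*|    - &/32|'
}
```

Copy the output into the settings file's existing `egress` block. DNS answers
can change, so check the list again after changes to the cluster.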

Those policies do not govern traffic from a pod to the cluster's own nodes.
Kubernetes always allows traffic between a pod and the node it runs on, and
most policy engines do not apply address-range rules to cluster nodes, so the
ports a node listens on are closed on the nodes themselves, as
[Node isolation you own](#node-isolation-you-own) describes.

A CMA server on a private address falls inside the blocked ranges, yet the
sandboxes dial it directly for every session. The `cidr` or `pods` form of
`egress.cmaServer` opens it with a policy of its own,
`cma-sandbox-to-server`.
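
A sketch of a settings file for the `cidr` form. The file name, addresses and
port are examples, and placing `port` beside `cidr` is an assumption to check
against `chart/values.yaml`:

```sh
# Hypothetical settings file for a server outside the cluster.
cat > cma-values-private-server.yaml <<'EOF'
platform: generic
egress:
  clusterCIDRs:
    - 203.0.113.10/32      # example: the cluster's API endpoint
  cmaServer:
    cidr: 10.20.0.5/32     # exactly one of public, pods and cidr
    port: 8443             # example port; placement is an assumption
EOF
```

The Secret's `ANTHROPIC_BASE_URL` should name the same server and port.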

IPv6 egress is closed entirely, and the chart has no setting that opens it: a
cluster's IPv6 ranges are usually global addresses that no fixed except list
can name.

`egress.mode: fqdnGke` instead narrows egress to the addresses that named hosts
resolve to: the chart leaves out the internet policy, so
`egress.clusterCIDRs` may stay empty, and allows port 443 on each host in
`egress.fqdnGke.hosts`. The list must hold the CMA server's host, which is the
default `api.anthropic.com` unless you use a custom base URL. It must also hold
every host your agents' commands need, such as a package index or a git host,
because those commands run inside the sandbox. Use it for sessions that handle
sensitive data: a prompt-injected agent can send what it reads to any address
the sandbox can reach. The mode is not the default because it is GKE-only,
needs Dataplane V2 and is hostname-based: a connection to an IP the sandbox
never resolved, or to an address that a permitted name resolved to earlier, is
not matched by it. It filters where a sandbox connects, not what it sends.

The list controls where a sandbox may connect, not which names it may look up.
A sandbox can still ask the cluster's DNS to resolve any name, so code inside
it can send data out inside those lookups, to whoever runs the name server of
a domain it chooses. Unlike `publicInternet`, this mode also has no list of
excluded internal ranges: it trusts each listed name's DNS to say where that
host is. List only hosts whose DNS you trust.
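
A sketch of a settings file for this mode, assuming `hosts` is a plain list of
names (check `chart/values.yaml`). The file name is made up, and the hosts
after the first are examples for agents that install Python packages:

```sh
# Hypothetical settings file for hostname egress on GKE with Dataplane V2.
cat > cma-values-fqdn.yaml <<'EOF'
platform: gke
egress:
  mode: fqdnGke
  cmaServer:
    public: true
  fqdnGke:
    hosts:                       # assumption: a list of host names
      - api.anthropic.com        # the CMA server's host
      - pypi.org                 # example: a package index
      - files.pythonhosted.org   # example: where that index serves files
EOF
```

Each host you add is also a place a sandbox can send data, so keep the list
short.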

On other platforms `publicInternet` is the only mode. Kubernetes lets traffic
through when any policy allows it, so a NetworkPolicy of your own cannot narrow
what `cma-sandbox-internet` allows.

`gke.dns` tells the chart how a GKE cluster serves DNS: `kubeDns` (the chart's
default), `cloudDns` (Cloud DNS for GKE, which Autopilot clusters use) or
`nodeLocalCache`. A Standard cluster runs NodeLocal DNSCache when
`gcloud container clusters describe CLUSTER --format 'value(addonsConfig.dnsCacheConfig.enabled)'`
prints `True`. On a kube-dns cluster with the cache, DNS queries from
gVisor pods to the kube-dns ClusterIP are dropped, because GKE Sandbox does
not support the cache's node-level interception, so `nodeLocalCache` points
the sandboxes at the cluster's `kube-dns-upstream` Service instead. Put the
address that
`kubectl -n kube-system get svc kube-dns-upstream -o jsonpath='{.spec.clusterIP}'`
prints in `gke.kubeDnsUpstreamIP`. The sandboxes get that nameserver and the
cluster's usual search list, which the fetch container needs because it dials
the dispatcher by its short Service name.
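
For a Standard cluster on kube-dns, the two lookups combine into the sketch
below. The function name is made up. It does not detect Cloud DNS, so on such
a cluster set `gke.dns: cloudDns` by hand:

```sh
# Hypothetical helper: prints the gke DNS settings for kube-dns cluster $1.
# Assumption: kubectl's current context is the same cluster.
gke_dns_values() {
  cache=$(gcloud container clusters describe "$1" --format 'value(addonsConfig.dnsCacheConfig.enabled)') || return 1
  if [ "$cache" = True ]; then
    # With the cache on, sandboxes must bypass the kube-dns ClusterIP.
    ip=$(kubectl -n kube-system get svc kube-dns-upstream -o jsonpath='{.spec.clusterIP}') || return 1
    printf 'gke:\n  dns: nodeLocalCache\n  kubeDnsUpstreamIP: %s\n' "$ip"
  else
    printf 'gke:\n  dns: kubeDns\n'
  fi
}
```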

## A second environment and upgrades

A second environment is a second namespace, labelled the same way, with its
own Secret and its own certificate, whose name is that namespace's Service
address, and a second `helm install` into it with the same settings file.

On `eks`, leave `runtimeClass.create` out of that file. The first release
keeps creating the RuntimeClass, and every later release passes
`--set runtimeClass.create=false` on its own `helm install` and on every
`helm upgrade` of that release:

```sh
helm install cma-second oci://us-docker.pkg.dev/anthropic-public-registry/sandboxes/charts/cma-sandboxes --version <version> --namespace cma-second -f cma-values.yaml --set runtimeClass.create=false --wait
```

A RuntimeClass belongs to the whole cluster, the first release created it,
and Helm refuses to create an object another release owns. With
`runtimeClass.create: false` in the shared file instead, the first release's
next upgrade would remove the RuntimeClass that the sandboxes of every
environment run under.
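
The flag is easy to forget on a later upgrade, so a wrapper can add it. This
is a sketch for `eks` with made-up names, assuming the release called `cma`
created the RuntimeClass:

```sh
CHART=oci://us-docker.pkg.dev/anthropic-public-registry/sandboxes/charts/cma-sandboxes
RUNTIMECLASS_OWNER=cma   # assumption: the first release installed

# Hypothetical helper: upgrade_release RELEASE NAMESPACE VERSION
upgrade_release() {
  release=$1 namespace=$2 version=$3
  set -- upgrade "$release" "$CHART" --version "$version" --namespace "$namespace" -f cma-values.yaml --wait
  # Every release but the owner must leave the RuntimeClass alone.
  [ "$release" = "$RUNTIMECLASS_OWNER" ] || set -- "$@" --set runtimeClass.create=false
  helm "$@"
}
```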

Before an upgrade on `gke`, read
[Upgrading a GKE cluster](#upgrading-a-gke-cluster). The 0.1.0 dispatcher image
does not start there under the newer chart, so update pinned digests or
`image.tag` in the same upgrade.

To upgrade, run `helm upgrade` with the newer release's version and the same
settings file, then run `preflight` again, built from that release's tag:

```sh
helm upgrade cma oci://us-docker.pkg.dev/anthropic-public-registry/sandboxes/charts/cma-sandboxes --version <newer version> --namespace cma -f cma-values.yaml --wait
```

The newer chart names the newer images by its own version. If your settings
file holds the two digests, replace them with the newer release's, or the old
images keep running. If you mirror the images or build your own, push the
newer ones under the newer release's version first, and if your settings file
sets `image.tag`, change it to that tag. Images pushed under the tag the
cluster already runs restart nothing: the old images keep running, and
`helm upgrade` still reports success. In both cases, a 0.1.0 dispatcher image
on `gke` stops instead of running on, unless `gke.sandboxAPIVersion` is
`v1alpha1`.
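
Because a successful upgrade does not prove the images moved, it helps to list
what the pods name. A sketch under a made-up name, which skips init containers:

```sh
# Hypothetical helper: prints each distinct container image in namespace $1.
pod_images() {
  kubectl -n "$1" get pods \
    -o jsonpath='{range .items[*]}{range .spec.containers[*]}{.image}{"\n"}{end}{end}' |
    sort -u
}
```

After the upgrade, `pod_images cma` should show the newer dispatcher tag or
digest. Sandboxes created before the upgrade may still show the older image.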

## Upgrading a GKE cluster

Move each Helm release to the `v1beta1` Agent Sandbox API before the cluster
reaches GKE 1.37.2-gke.1325000, which removes `v1alpha1`. GKE 1.35 serves
`v1alpha1` alone, and GKE serves both from 1.36.3-gke.1767000. The chart takes
`v1beta1` at a `helm install` or `helm upgrade` on a cluster that serves it, and
the dispatcher takes it when it starts. Release 0.1.0 uses `v1alpha1` alone.
For a cluster already on 1.37.2-gke.1325000 or later, follow the recovery
passages after step 3 in place of the steps. This command lists what the
cluster serves:

```sh
kubectl api-versions | grep agents.x-k8s.io
```

Google warns that sandboxes not yet moved to `v1beta1` can stop working after an
upgrade to 1.36.3-gke.1767000 or later. Make that upgrade yourself when few
sessions are running, and take the steps below as soon as the command lists both
versions.
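
For a script that waits on that condition, the output can be reduced to one
line. A sketch under a made-up name:

```sh
# Hypothetical helper: prints the distinct Agent Sandbox versions on one line.
served_sandbox_versions() {
  # Lines look like GROUP/VERSION; keep the groups ending in agents.x-k8s.io.
  kubectl api-versions |
    awk -F/ '$1 ~ /agents\.x-k8s\.io$/ { print $2 }' | sort -u | paste -s -d ' ' -
}
```

A cluster stuck on 1.37.2-gke.1325000 lists both versions too, so read the
result together with the cluster's GKE version.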

A maintenance exclusion keeps GKE from upgrading the cluster before you are
ready. "No minor upgrades" is enough on 1.35, and on 1.36 from
1.36.3-gke.1767000. A cluster on an earlier 1.36 patch, or on 1.37, needs "no
upgrades", which lasts 90 days at most. To choose when the move to `v1beta1`
happens, set `gke.sandboxAPIVersion: v1alpha1` and run `helm upgrade` before
the cluster serves both versions, and remove the setting in step 1.

1. Delete the warm pool, upgrade the release and restart the dispatcher. The
   pool is empty on GKE, and what the earlier controller recorded on it would
   stop a later `helm upgrade`. Update the digests or `image.tag` if you set
   them. Helm 4.0.0 to 4.1.0 deletes an object whose API version changes, so
   the chart refuses any upgrade run with those Helm versions while the
   cluster serves both API versions. Run:

   ```sh
   kubectl -n cma delete sandboxwarmpool cma-sandbox
   helm upgrade cma oci://us-docker.pkg.dev/anthropic-public-registry/sandboxes/charts/cma-sandboxes --version <newer version> --namespace cma -f cma-values.yaml --wait
   kubectl -n cma rollout restart deployment cma-dispatcher
   ```

2. Store every Agent Sandbox object in the cluster as `v1beta1`, which an empty
   patch does. Once GKE removes `v1alpha1`, an object still stored that way
   cannot be read or deleted, and listing its type across the cluster fails. If
   another application uses Agent Sandbox on the cluster, migrate its objects
   first, as the project's
   [migration guide](https://agent-sandbox.sigs.k8s.io/docs/getting_started/api-migration-guide/)
   says:

   ```sh
   for type in sandboxes.agents.x-k8s.io sandboxclaims.extensions.agents.x-k8s.io sandboxtemplates.extensions.agents.x-k8s.io sandboxwarmpools.extensions.agents.x-k8s.io; do
     kubectl get "$type" -A -o jsonpath='{range .items[*]}{.metadata.namespace} {.metadata.name}{"\n"}{end}' |
       while read -r namespace name; do kubectl -n "$namespace" patch "$type" "$name" --type=merge -p '{}'; done
   done
   ```

   Run it again until every line ends in `patched (no change)`. If a patch is
   refused, fix that object first, because Kubernetes accepts the next command
   without checking how objects are stored.

   Then take `v1alpha1` off the stored versions that each of the four resource
   types records. This changes the whole cluster, so run it once, as a cluster
   administrator. Kubernetes never does so by itself. While a type records
   `v1alpha1`, GKE 1.37.2-gke.1325000 cannot update it, and the cluster refuses
   every new sandbox:

   ```sh
   for type in sandboxes.agents.x-k8s.io sandboxclaims.extensions.agents.x-k8s.io sandboxtemplates.extensions.agents.x-k8s.io sandboxwarmpools.extensions.agents.x-k8s.io; do
     kubectl patch crd "$type" --subresource=status --type=merge -p '{"status":{"storedVersions":["v1beta1"]}}'
   done
   ```

3. Point what existing sandboxes own at the new version. Without this step,
   once `v1alpha1` is gone, Kubernetes leaves a volume or a Secret behind when
   it deletes the sandbox:

   ```sh
   for object in $(kubectl -n cma get pvc,secrets,pods,services -o jsonpath='{range .items[?(@.metadata.ownerReferences[0].apiVersion=="agents.x-k8s.io/v1alpha1")]}{.kind}/{.metadata.name} {end}'); do
     kubectl -n cma patch "$object" --type=json -p '[{"op":"replace","path":"/metadata/ownerReferences/0/apiVersion","value":"agents.x-k8s.io/v1beta1"}]'
   done
   ```

Each of the four Agent Sandbox resource types records the versions its objects
have been stored as. If the cluster reached 1.37.2-gke.1325000 while a type
still recorded `v1alpha1`, GKE cannot update that type. `kubectl api-versions`
goes on printing both versions, and no session gets or resumes a sandbox. The
dispatcher's log then has `failed to convert object version` and
`connection refused`. This command prints what one type records:

```sh
kubectl get crd sandboxes.agents.x-k8s.io -o jsonpath='{.status.storedVersions}'
```
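
The same check across all four types, as a read-only sketch under a made-up
name:

```sh
# Hypothetical helper: prints each type that still records v1alpha1.
types_recording_v1alpha1() {
  for type in sandboxes.agents.x-k8s.io sandboxclaims.extensions.agents.x-k8s.io sandboxtemplates.extensions.agents.x-k8s.io sandboxwarmpools.extensions.agents.x-k8s.io; do
    stored=$(kubectl get crd "$type" -o jsonpath='{.status.storedVersions}') || return 1
    case "$stored" in *v1alpha1*) echo "$type" ;; esac
  done
}
```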

If the first command of step 2 patched every object while the cluster was on
1.36.3-gke.1767000 or a later 1.36 version, run the last command of step 2. GKE
retries its update of the types about once a minute, and the update is done
when `kubectl api-versions` prints `v1beta1` alone. A release that skipped step 1
then needs the commands below. If the first command did not patch every object,
some may still be stored as `v1alpha1`, and the last command could leave every
object of their type unreadable, so ask Google Cloud support before you run it.

If GKE removed `v1alpha1` before step 1, `kubectl api-versions` prints `v1beta1`
alone and `helm upgrade` stops with `no matches for kind "SandboxTemplate"`.
Run the commands below in place of step 1, and only once
`kubectl api-versions` no longer prints `v1alpha1`. They delete the two objects
Helm cannot update and Helm's history of the release, then install over the
remaining objects. They delete no sandbox, volume or network policy. Remove
`gke.sandboxAPIVersion`, and keep every other `egress` and `gke` setting as the
release has it, because this install removes no policy that other settings
would drop. No session gets or resumes a sandbox until the commands finish:

```sh
kubectl -n cma delete sandboxtemplate,sandboxwarmpool cma-sandbox --ignore-not-found
kubectl -n cma delete secret -l owner=helm,name=cma
helm install cma oci://us-docker.pkg.dev/anthropic-public-registry/sandboxes/charts/cma-sandboxes --version <newer version> --namespace cma -f cma-values.yaml --wait
kubectl -n cma rollout restart deployment cma-dispatcher
```

Then run step 3. A volume whose sandbox was deleted before that step stays
until you delete it: compare `kubectl -n cma get pvc` with
`kubectl -n cma get sandboxes`.
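
That comparison can be sketched as below. The function name is made up, and it
assumes, as step 3 does, that a volume's first owner reference is its sandbox.
It lists candidates and deletes nothing:

```sh
# Hypothetical helper: prints each claim in namespace $1 whose owning Sandbox
# no longer exists.
orphan_claims() {
  live=$(kubectl -n "$1" get sandboxes -o jsonpath='{range .items[*]}{.metadata.name}{"\n"}{end}') || return 1
  kubectl -n "$1" get pvc \
    -o jsonpath='{range .items[*]}{.metadata.name} {.metadata.ownerReferences[0].kind} {.metadata.ownerReferences[0].name}{"\n"}{end}' |
    while read -r claim kind owner; do
      [ "$kind" = Sandbox ] || continue   # skip claims a sandbox does not own
      printf '%s\n' "$live" | grep -Fqx -e "$owner" || echo "$claim"
    done
}
```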

## Rotating the environment key

1. Create a new key for the same environment in the Console.
2. Replace it in the Secret and restart the dispatcher, which is the only
   reader:

   ```sh
   kubectl -n cma create secret generic cma-environment \
     --from-literal=ANTHROPIC_ENVIRONMENT_KEY="$NEW_KEY" \
     --from-literal=ANTHROPIC_ENVIRONMENT_ID="$ENV_ID" \
     --from-literal=ANTHROPIC_BASE_URL="$BASE_URL" \
     --dry-run=client -o yaml | kubectl apply -f -
   kubectl -n cma rollout restart deployment/cma-dispatcher
   ```

3. Revoke the old key once the sessions that started under it have gone
   idle. Session tokens already handed to sandboxes were issued under the old
   key, and where revoking a key also ends the tokens issued under it, those
   sessions lose their work in progress.
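
Before step 3 it is worth confirming that step 2 took effect. This sketch has
a made-up name, assumes the default Secret name, and compares without printing
the key:

```sh
# Hypothetical helper: succeeds when the Secret in namespace $1 holds key $2.
secret_holds_key() {
  stored=$(kubectl -n "$1" get secret cma-environment -o jsonpath='{.data.ANTHROPIC_ENVIRONMENT_KEY}') || return 1
  # Secret data is base64; tr removes the line breaks base64 adds.
  [ "$stored" = "$(printf '%s' "$2" | base64 | tr -d '\n')" ]
}
```

Run `secret_holds_key cma "$NEW_KEY"`, then
`kubectl -n cma rollout status deployment/cma-dispatcher` to wait for the
restarted pod.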

## Removal

The chart's network policies are what confine a running sandbox, so remove
them only after the last sandbox is gone. The sandboxes the dispatcher made
for sessions, and their volumes, are not part of the Helm release:
`helm uninstall` on its own removes the policies and leaves those sandboxes
running, free to reach the metadata server, the cluster's API endpoint and the
private ranges. Remove in this order:

```sh
# 1. Stop the dispatcher, so it makes no new sandboxes:
kubectl -n cma scale deployment cma-dispatcher --replicas=0
# 2. Delete the warm pool and every sandbox claim, and on gke every sandbox:
kubectl -n cma delete sandboxwarmpool cma-sandbox
kubectl -n cma delete sandboxclaims --all
kubectl -n cma delete sandboxes --all          # gke only
#    Wait for the garbage collection: repeat this until it finds nothing.
kubectl -n cma get sandboxes,pods,pvc
# 3. Uninstall the release, which removes the network policies:
helm uninstall cma --namespace cma
# 4. Delete the namespace:
kubectl delete namespace cma
```
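
In a script, the repeated check in step 2 can be a loop that gates step 3. A
minimal sketch; the name `wait_until_empty` and its defaults (60 tries, 5
seconds apart) are assumptions to tune for your cluster.

```sh
# wait_until_empty (hypothetical helper): poll until the cma namespace has no
# sandboxes, pods or PVCs. $1 is the number of tries, $2 the seconds between.
wait_until_empty() {
  tries=${1:-60}   # assumed default
  pause=${2:-5}    # assumed default
  left=
  while [ "$tries" -gt 0 ]; do
    # A failed query must not count as an empty namespace.
    left=$(kubectl -n cma get sandboxes,pods,pvc -o name) || return 1
    if [ -z "$left" ]; then
      return 0
    fi
    tries=$((tries - 1))
    sleep "$pause"
  done
  printf 'still present:\n%s\n' "$left" >&2
  return 1
}
```

With `wait_until_empty && helm uninstall cma --namespace cma`, the network
policies stay in place if anything is still there when the tries run out.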

Step 2 lets the controller release the sandboxes and their volumes, and it is
done when the check prints `No resources found in cma namespace.` A remaining
claim keeps its volume, and a `Retain` storage class keeps the backing disk.

In step 3 Helm skips the warm pool, which is already gone, and removes the
rest of the release: the dispatcher, the network policies, and what the chart
keeps outside the namespace. That is the cluster-wide binding that lets the
dispatcher ask the cluster who a sandbox's token belongs to and, on `eks`, the
RuntimeClass when this release created it. Other releases on the cluster may
rely on that RuntimeClass, so remove the release that created it last. Revoke
the environment key if the environment is not moving elsewhere.
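
PersistentVolumes are cluster-wide, so the ones a `Retain` storage class kept
outlive the namespace. A sketch that lists them by the namespace of their last
claim; the name `retained_volumes` is made up for this example.

```sh
# retained_volumes (hypothetical helper): print each PersistentVolume with the
# Retain policy whose claim is, or was, in namespace $1.
retained_volumes() {
  kubectl get pv -o jsonpath='{range .items[*]}{.metadata.name} {.spec.claimRef.namespace} {.spec.persistentVolumeReclaimPolicy}{"\n"}{end}' |
    awk -v ns="$1" '$2 == ns && $3 == "Retain" { print $1 }'
}
```

Run it as `retained_volumes cma`. Deleting such a PersistentVolume leaves its
backing disk in place, so delete the disk separately once its data is no
longer needed.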

## Node isolation you own

gVisor is the boundary between model-authored commands and the node's
kernel, and the chart can only ask for it. The rest is cluster
configuration:

- Run sandboxes on their own node pool, tainted so nothing else lands
  there, and keep the dispatcher and any other workload off it.
- Give the sandbox nodes the least cloud identity you can: a node IAM role
  or service account with no permissions beyond pulling images and writing
  logs. On EKS require IMDSv2 and set the instance metadata hop limit to 1, so
  a pod cannot reach the node's credentials even if a network policy lets the
  request through; on GKE use metadata concealment or Workload Identity, which
  the sandbox nodes need anyway.
- A sandbox must not be able to connect to the ports a node listens on,
  and NetworkPolicy cannot enforce that. Behind those ports are the kubelet
  (which asks for credentials), sshd, and above all any node agent a
  DaemonSet puts on the pool. DaemonSets usually tolerate the pool's taint,
  and many of their agents listen without authentication. On sandbox nodes
  whose boot you control (an EKS node group with your own launch template,
  or your own Kubernetes), run the commands below at every boot before the
  kubelet starts, for example from a systemd unit the node's user data
  installs. Make the kubelet's start depend on that unit, so that a node
  without the rules runs no sandbox:

  ```sh
  for tables in iptables ip6tables; do
    $tables -w -t mangle -I PREROUTING 1 -i eni+ -m addrtype --dst-type LOCAL -m conntrack --ctstate NEW -j DROP
    $tables -w -I INPUT 1 -i eni+ -m conntrack --ctstate NEW -j DROP
  done
  ```

  `eni+` matches the host side of every pod's network interface under the
  AWS VPC CNI; another network plugin uses another prefix, which `ip link`
  on a node shows. The first rule drops each connection a pod opens to an
  address its node holds, node ports of NodePort and LoadBalancer Services
  included. The second drops each connection that ends at the node once
  kube-proxy has rewritten its destination. Neither touches the node's own
  probes of its pods. Install the IPv6 pair even on an IPv4 cluster, because
  pod interfaces have link-local IPv6 addresses.

  Only sandboxes run on these nodes, so nothing they need is lost, except in
  two cases where the node holds an address sandboxes use. In both, insert a
  rule with `-j ACCEPT` ahead of each of the two rules:

  - With NodeLocal DNSCache, for the cache's address on port 53, for UDP and
    for TCP.
  - With kube-proxy in IPVS mode, for the cluster DNS Service's address on
    port 53, the `cma-dispatcher` Service's address on TCP port 8443, and a
    server in the cluster on its Service's address and port.

  Have each rule name one address, one protocol and one port, because a rule
  that accepts an address on every port opens the kubelet too.

  On GKE, where you do not control the nodes' boot and Dataplane V2 leaves
  every node's ports reachable, keep DaemonSets whose agents listen without
  authentication off the cluster or off the sandbox pool.
- Keep gVisor and the node kernel current; a sandbox escape is a
  gVisor or kernel bug, and both projects ship fixes regularly.
- Revisit `egress.clusterCIDRs` when the cluster's IP ranges change.
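
The node port rules above can be installed roughly like this from a node's
user data. The sketch assumes a systemd node image whose kubelet unit is
`kubelet.service`, user data that runs before the kubelet first starts, the
AWS VPC CNI, and NodeLocal DNSCache on `169.254.20.10`. The names
`install_node_firewall`, `cma-node-firewall` and `allow` are made up for this
example.

```sh
# install_node_firewall (hypothetical helper): write the rules script, its
# unit and a kubelet drop-in. $1 is an optional root directory to write under.
install_node_firewall() {
  root=${1:-}
  mkdir -p "$root/usr/local/sbin" "$root/etc/systemd/system/kubelet.service.d"

  cat > "$root/usr/local/sbin/cma-node-firewall" <<'EOF'
#!/bin/sh
set -eu
for tables in iptables ip6tables; do
  $tables -w -t mangle -I PREROUTING 1 -i eni+ -m addrtype --dst-type LOCAL -m conntrack --ctstate NEW -j DROP
  $tables -w -I INPUT 1 -i eni+ -m conntrack --ctstate NEW -j DROP
done
# allow ADDRESS PROTOCOL PORT. Inserting at position 1 after the DROP rules
# exist puts each ACCEPT rule ahead of them.
allow() {
  case $1 in *:*) tables=ip6tables ;; *) tables=iptables ;; esac
  $tables -w -t mangle -I PREROUTING 1 -i eni+ -d "$1" -p "$2" --dport "$3" -j ACCEPT
  $tables -w -I INPUT 1 -i eni+ -d "$1" -p "$2" --dport "$3" -j ACCEPT
}
# Assumption: NodeLocal DNSCache on this address. Drop both lines without it.
allow 169.254.20.10 udp 53
allow 169.254.20.10 tcp 53
EOF
  chmod 755 "$root/usr/local/sbin/cma-node-firewall"

  cat > "$root/etc/systemd/system/cma-node-firewall.service" <<'EOF'
[Unit]
Description=Keep sandbox pods off the ports of the node
Before=kubelet.service

[Service]
Type=oneshot
RemainAfterExit=yes
ExecStart=/usr/local/sbin/cma-node-firewall
EOF

  # Assumption: the kubelet's unit is kubelet.service.
  cat > "$root/etc/systemd/system/kubelet.service.d/10-cma-node-firewall.conf" <<'EOF'
[Unit]
Requires=cma-node-firewall.service
After=cma-node-firewall.service
EOF
}
```

Run `install_node_firewall && systemctl daemon-reload` as root. `Requires=`
together with `After=` keeps the kubelet from starting when the script fails,
and `set -e` makes the script fail when any rule cannot be installed.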
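
The EKS metadata settings in the list above can be audited from the AWS CLI.
A sketch, assuming the sandbox pool is a managed node group, so that its
instances carry the `eks:nodegroup-name` tag; the name `open_metadata_nodes`
is made up for this example.

```sh
# open_metadata_nodes (hypothetical helper): print each running instance of
# node group $1 that allows IMDSv1 or has a hop limit other than 1.
# Assumption: the instances carry the eks:nodegroup-name tag.
open_metadata_nodes() {
  aws ec2 describe-instances \
    --filters "Name=tag:eks:nodegroup-name,Values=$1" Name=instance-state-name,Values=running \
    --query 'Reservations[].Instances[].[InstanceId,MetadataOptions.HttpTokens,MetadataOptions.HttpPutResponseHopLimit]' \
    --output text |
    awk '$2 != "required" || $3 != 1 { print $1 }'
}
```

Fix what it finds in the node group's launch template rather than on the
instances, so that replacement nodes get the same settings.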

## Known gaps

- The worker needs `ant` 1.32.0 or later, the first release that reads the
  work item's secret payload from `ANTHROPIC_WORK_SECRET_FILE` and runs
  without an environment key; `../image/Dockerfile` pins a release that
  does. An older `ANT_VERSION` builds an image whose worker refuses to start.
- Both images leave four root certificates out of their trust store: emSign
  ECC Root CA - G3, emSign Root CA - C1, emSign ECC Root CA - C3 and AAA
  Certificate Services. A program in either image that reads the store cannot
  connect over TLS to a service whose certificate chain ends only at one of
  those roots.
- `egress.mode: fqdnGke` does not filter DNS lookups and has no list of
  excluded internal ranges ([Network egress](#network-egress)).
- A session token has a limited life. A sandbox still running a session when
  its token expires is dropped by the server, and the session's next message
  queues new work.
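
A build that sets its own `ANT_VERSION` can check the `ant` minimum first and
fail early, instead of producing a worker that refuses to start. A minimal
sketch, assuming a plain `major.minor.patch` version and a `sort` that has
`-V`; the name `ant_version_ok` is made up for this example.

```sh
# ant_version_ok (hypothetical helper): succeed when version $1 is 1.32.0 or
# later. Assumptions: major.minor.patch, optionally with a leading v, and
# sort -V.
ant_version_ok() {
  version=${1#v}
  lowest=$(printf '%s\n%s\n' 1.32.0 "$version" | sort -V | head -n 1)
  [ "$lowest" = 1.32.0 ]
}
```

Run it as `ant_version_ok "$ANT_VERSION"`. The version sort matters: compared
as text, 1.4.0 would pass for newer than 1.32.0.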
