# cma-sandboxes

The Helm chart for the Kubernetes recipe that [`../README.md`](../README.md) describes.
That file is the install guide; this one says what the chart holds.

One release installs the sandboxes of one environment into one namespace: the `cma-dispatcher` Deployment, Service and RBAC, the `cma-sandbox` ServiceAccount, SandboxTemplate and SandboxWarmPool, and the NetworkPolicies.
Object names are fixed, not prefixed with the release name, because the dispatcher's defaults, the certificate's name and the fetch container's URL assume them.
`platform` chooses everything that differs between kinds of cluster (`templates/_helpers.tpl`), and `../chart_test.go` renders each one.
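
A quick way to see what one release holds is to render it and keep only the kinds and names.
This is a rough sketch, assuming it runs from the chart directory and that the templates indent `metadata.name` by two spaces; `list_objects` is a hypothetical helper, not part of the chart.

```sh
# Hypothetical helper: print the kind and name lines of one render.
# Assumes the current directory is the chart and the namespace is "cma".
list_objects() {
  release=$1 values=$2
  # Keep top-level "kind:" lines and "name:" lines indented two spaces (assumed layout).
  helm template "$release" . --namespace cma -f "$values" | grep -E '^(kind|  name):'
}
```

Running `list_objects one my-values.yaml` and `list_objects two my-values.yaml` should print the same names, since the release name is not a prefix.
The filter is a text match, so other `name:` keys at that depth, such as a RoleBinding's `roleRef`, show up too.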

## What you provide first

The chart installs none of these; `../README.md` says how to set up each one.

- The Agent Sandbox controller and its resource types: the GKE add-on, or the upstream controller with its extensions.
- Nodes that run gVisor and, on any cluster other than EKS, the RuntimeClass that names them.
- A CNI that enforces NetworkPolicy.
- The namespace, labelled `pod-security.kubernetes.io/enforce=restricted`.
- In that namespace: the environment Secret (`environment.secretName`), the dispatcher's TLS Secret (`tls.secretName`) and the CA ConfigMap (`tls.caConfigMap`).
  No value of this chart holds the environment key or a private key.
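
The namespace items can be checked before an install.
This is a minimal sketch, assuming `kubectl` already points at the target cluster; `preflight` is a hypothetical helper, and it leaves the controller, the nodes and the CNI unchecked.

```sh
# Hypothetical helper: check the namespace label and the three objects the chart expects.
# Pass the names set in environment.secretName, tls.secretName and tls.caConfigMap.
preflight() {
  ns=$1 env_secret=$2 tls_secret=$3 ca_configmap=$4

  # The dots inside the label key are escaped so JSONPath reads it as one key.
  level=$(kubectl get namespace "$ns" \
    -o 'jsonpath={.metadata.labels.pod-security\.kubernetes\.io/enforce}') || return 1
  if [ "$level" != restricted ]; then
    echo "namespace $ns enforces '$level', not 'restricted'" >&2
    return 1
  fi

  # kubectl exits non-zero if any of the named objects is missing.
  kubectl get --namespace "$ns" \
    "secret/$env_secret" "secret/$tls_secret" "configmap/$ca_configmap" -o name
}
```

Call it as `preflight cma <environment-secret> <tls-secret> <ca-configmap>`.
With `-o name` it prints object names only, so no Secret data reaches the terminal.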

The dispatcher and sandbox images come from `us-docker.pkg.dev/anthropic-public-registry/sandboxes`, tagged with the chart's own version, unless `image.registry` and `image.tag` say otherwise.
`image.dispatcherDigest` and `image.sandboxDigest` pin them by digest.
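
Digest pins can sit in a small values file of their own.
This sketch takes the two digests the release's notes list; `pin_values` and `pins.yaml` are hypothetical names.

```sh
# Hypothetical helper: print a values fragment that pins both images by digest.
pin_values() {
  printf 'image:\n  dispatcherDigest: "%s"\n  sandboxDigest: "%s"\n' "$1" "$2"
}
```

Write it with `pin_values <dispatcher-digest> <sandbox-digest> > pins.yaml`, then add `-f pins.yaml` after your main values file, since Helm gives the later file priority.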

## Render and install

```sh
helm template cma oci://us-docker.pkg.dev/anthropic-public-registry/sandboxes/charts/cma-sandboxes --version <version> --namespace cma -f my-values.yaml
helm install cma oci://us-docker.pkg.dev/anthropic-public-registry/sandboxes/charts/cma-sandboxes --version <version> --namespace cma -f my-values.yaml
```

`examples/` has one worked values file per platform.
On `gke` the SandboxTemplate and the SandboxWarmPool use `v1beta1` where the cluster serves it and `v1alpha1` otherwise.
`helm template` does not ask the cluster what it serves, so it writes `v1alpha1` unless given `--api-versions extensions.agents.x-k8s.io/v1beta1`.
Setting `gke.sandboxAPIVersion` names the version outright instead.
`values.yaml` documents every setting, and `values.schema.json` refuses a misspelled key.
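
To make a `gke` render match what an install would choose, one option is to ask the cluster first and pass `--api-versions` only when it serves `v1beta1`.
This is a sketch, assuming `kubectl` points at the target cluster and the values file sets `platform` to `gke`; `render_gke` is a hypothetical helper.

```sh
# Hypothetical helper: render with the sandbox API version the cluster serves.
render_gke() {
  version=$1 values=$2
  chart=oci://us-docker.pkg.dev/anthropic-public-registry/sandboxes/charts/cma-sandboxes
  api=extensions.agents.x-k8s.io/v1beta1

  # Stop if the cluster is unreachable, rather than fall back to v1alpha1 silently.
  served=$(kubectl api-versions) || return 1

  # Reuse the positional parameters to hold the optional flag.
  set --
  if printf '%s\n' "$served" | grep -qxF "$api"; then
    set -- --api-versions "$api"
  fi

  helm template cma "$chart" --version "$version" --namespace cma -f "$values" "$@"
}
```

Call it as `render_gke <version> my-values.yaml`.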

The chart refuses to install if `egress.clusterCIDRs` is empty and `egress.clusterIsPrivate` is not true, so the cluster's API endpoint is never left reachable by omission.
IPv6 egress stays closed; no setting opens it.
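
The two ways past that check can be sketched as values fragments.
This assumes `egress.clusterCIDRs` is a list of CIDR strings; `egress_values` and its `private` argument are hypothetical, and the CIDR in the usage line comes from a documentation range.

```sh
# Hypothetical helper: print an egress fragment from CIDRs or the word "private".
# Like the chart, it refuses an empty choice instead of picking a default.
egress_values() {
  case "${1:-}" in
    '')
      echo "give one or more CIDRs, or 'private'" >&2
      return 1
      ;;
    private)
      printf 'egress:\n  clusterIsPrivate: true\n'
      ;;
    *)
      # Assumed shape: one list item per CIDR argument.
      printf 'egress:\n  clusterCIDRs:\n'
      printf '    - %s\n' "$@"
      ;;
  esac
}
```

For example, `egress_values 203.0.113.0/24 > egress.yaml` writes a file to pass with a further `-f egress.yaml`.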
